# project-artifact

Generate and publish a **living status page** for a project that's too big for one update:
a migration, a launch, a research effort, or anything else with several workstreams tracked
over time. The page is a single self-contained, tabbed HTML file. It covers the overview and
success criteria, the workstream sequence, and an always-visible "Next steps" strip, and
adds background, plan, risks, and FAQ tabs when they earn their place. Claude Code's
built-in `Artifact` tool publishes it to a private `claude.ai/code/artifact/...` page that
you can share with teammates.
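
As a rough picture of that layout, here is a minimal sketch of a single-file page with core
tabs, optional tabs, and a strip that stays visible. The `render_page` function, the tab
labels, the markup, and the sample content are hypothetical, not the plugin's template.

```python
from html import escape

# Assumption: these labels and the markup are illustrative, not the plugin's template.
CORE_TABS = ["Overview", "Workstreams"]
OPTIONAL_TABS = ["Background", "Plan", "Risks", "FAQ"]

# Inline script: clicking the i-th button shows the i-th panel and hides the others.
SCRIPT = """
const panels = document.querySelectorAll("section");
document.querySelectorAll("nav button").forEach((button, i) => {
  button.addEventListener("click", () => {
    panels.forEach((panel, j) => { panel.hidden = i !== j; });
  });
});
"""


def render_page(title: str, sections: dict[str, str], next_steps: list[str]) -> str:
    """Hypothetical helper: return one HTML string with no external assets."""
    # Optional tabs appear only when they have content.
    tabs = CORE_TABS + [tab for tab in OPTIONAL_TABS if sections.get(tab)]
    buttons = "".join(f"<button>{escape(tab)}</button>" for tab in tabs)
    panels = []
    for i, tab in enumerate(tabs):
        hidden = "" if i == 0 else " hidden"  # only the first tab starts open
        panels.append(f"<section{hidden}>{escape(sections.get(tab, ''))}</section>")
    steps = "".join(f"<li>{escape(step)}</li>" for step in next_steps)
    return (
        f'<!doctype html><meta charset="utf-8"><title>{escape(title)}</title>'
        # The strip sits outside the panels, so switching tabs never hides it.
        f"<aside><h2>Next steps</h2><ul>{steps}</ul></aside>"
        f"<nav>{buttons}</nav>{''.join(panels)}<script>{SCRIPT}</script>"
    )


# Hypothetical content: Risks gets a tab; Background, Plan, and FAQ do not.
page = render_page(
    "Example migration",
    {"Overview": "Goals", "Workstreams": "Schema, backfill", "Risks": "Rollback gap"},
    ["Review backfill"],
)
```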

## Usage

- **Create one:** run `/project-artifact` (or just ask for a status page for your project)
  and point it at the project's sources, such as the repo and its PRs, a tracker, or a
  design doc. It builds the page, publishes it, and tells you the URL.
- **Share it:** the page is private to you until you share it from the claude.ai viewer.
- **Keep it current:** say "refresh the artifact" in any later session. The plugin
  remembers the project's sources and the published URL, re-gathers live state, redeploys
  to the **same URL**, and replies with a short summary of what changed.
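
The "what changed" summary in a refresh amounts to comparing the previous state with the
newly gathered one. A minimal sketch, using the state block embedded in each render: an
`as_of` time and a `workstreams` array whose entries carry `id`, `status`, and `owner`
(PR-driven projects use their own field list). The `summarize_changes` helper and the
sample values are hypothetical.

```python
def summarize_changes(previous: dict, current: dict) -> list[str]:
    """Hypothetical helper: list workstreams that were added, changed, or removed."""
    old = {w["id"]: w["status"] for w in previous["workstreams"]}
    new = {w["id"]: w["status"] for w in current["workstreams"]}
    lines = []
    for name, status in new.items():
        if name not in old:
            lines.append(f"added: {name} ({status})")
        elif old[name] != status:
            lines.append(f"changed: {name} ({old[name]} -> {status})")
    # Anything tracked last time but missing now counts as removed.
    lines.extend(f"removed: {name}" for name in old if name not in new)
    return lines


# Sample state blocks from two sessions.
before = {
    "as_of": "2026-01-05T09:00:00Z",
    "workstreams": [
        {"id": "schema", "status": "done", "owner": "alex"},
        {"id": "backfill", "status": "in progress", "owner": "sam"},
        {"id": "spike", "status": "open", "owner": "alex"},
    ],
}
after = {
    "as_of": "2026-01-12T09:00:00Z",
    "workstreams": [
        {"id": "schema", "status": "done", "owner": "alex"},
        {"id": "backfill", "status": "done", "owner": "sam"},
        {"id": "cutover", "status": "open", "owner": "sam"},
    ],
}

changes = summarize_changes(before, after)
print("\n".join(changes))
# changed: backfill (in progress -> done)
# added: cutover (open)
# removed: spike
```

Unchanged workstreams (`schema` here) are left out, which keeps the summary short.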

For software projects whose workstreams are pull requests, the page numbers the PR
sequence so the dependency order is obvious, and the plugin pulls live PR, CI, and review
state via the `gh` CLI.

## Requirements

- Claude Code's built-in `Artifact` tool, which requires a claude.ai login (sessions that
  use an API key, Bedrock, or Vertex don't have it). Claude Code Artifacts are available in
  beta on Team and Enterprise plans.
- Optional: the `gh` CLI, for PR-driven projects.

## Notes

- Per-project state (the config and the latest render) lives in the plugin's data
  directory on your machine; the published artifact is the shareable copy.
- Artifact URLs are minted by the server. The plugin records yours after the first publish
  so refreshes land on the same address. Bookmark it or add it to your team's hub so
  others can find it.
- Publishing needs an interactive session. Headless (`claude -p`) runs don't have the
  `Artifact` tool, so automation can build and update pages but cannot publish them.
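
The notes above can be sketched as a small local state file that separates building from
publishing and keeps the first URL. The plugin keeps each project's config as markdown in
`${CLAUDE_PLUGIN_DATA}/artifacts/<slug>/config.md`, with the `url` in its Artifact section,
and the render in `page.html` beside it by default. The helpers and the placeholder URL are
for illustration.

```python
import re
import tempfile
from pathlib import Path


def load_state(project_dir: Path) -> str:
    """Hypothetical helper: read the config, or start empty for a new project."""
    path = project_dir / "config.md"
    return path.read_text(encoding="utf-8") if path.exists() else ""


def save_state(project_dir: Path, state: str) -> None:
    """Hypothetical helper: write the config back to disk."""
    (project_dir / "config.md").write_text(state, encoding="utf-8")


def save_render(project_dir: Path, html: str) -> None:
    """Build step: needs no Artifact tool, so it could run headless."""
    (project_dir / "page.html").write_text(html, encoding="utf-8")


def record_publish(project_dir: Path, url: str) -> str:
    """After a publish: store the URL on first use and return the recorded one."""
    state = load_state(project_dir)
    match = re.search(r"^- url: (\S+)$", state, re.M)
    if match:
        return match.group(1)  # never overwrites an existing URL
    save_state(project_dir, state + f"## Artifact\n\n- url: {url}\n")
    return url


# A temporary directory stands in for the plugin's data directory.
with tempfile.TemporaryDirectory() as tmp:
    project = Path(tmp)
    save_render(project, "<p>v1</p>")
    url = record_publish(project, "https://example.com/placeholder")  # placeholder URL
    final_state = load_state(project)
```

Because the URL comes from the server, the local record is what tells a later session which
address to redeploy to.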
