# project-artifact — software (workstreams = PRs)

When the workstreams are PRs, everything in `SKILL.md` still applies. The only real
departure from the base template is the **X.Y numbering convention**; the rest of this file
covers how to pull PR state, a per-PR write-up fragment, and an *optional* menu of extras
for a heavyweight project.

**Number the PRs X.Y.** `X` is the stage and increments when a PR is blocked on the
previous stage; `Y` distinguishes PRs that can land in parallel within a stage (`2.0` needs
all of stage 1 merged; `1.1` and `1.2` can land alongside `1.0`). The numbers carry the
dependency order, so don't draw a DAG.
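
To see that the labels alone are enough, here is a minimal sketch that derives which PRs
are unblocked. The `ready_prs` helper and its `X.Y state` input format are hypothetical,
and it assumes a finished PR's state reads `merged`.

```bash
# Hypothetical helper: print the unmerged PRs in the lowest stage that isn't fully merged.
# stdin (assumed format): one "X.Y state" pair per line.
ready_prs() {
  awk '
    {
      label[NR] = $1; stage[NR] = int($1); state[NR] = $2   # int("2.1") is stage 2
      if ($2 != "merged" && (!found || stage[NR] < lowest)) { lowest = stage[NR]; found = 1 }
    }
    END {
      for (i = 1; i <= NR; i++)
        if (state[i] != "merged" && stage[i] == lowest) print label[i]
    }'
}

# Prints 1.1 and 1.2; 2.0 stays blocked until both merge.
printf '%s\n' '1.0 merged' '1.1 open' '1.2 open' '2.0 open' | ready_prs
```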

**Pull state live, every time, from the config's repos/author/branch-prefix.** On a first
build with no config yet, use the cwd repo, the current `gh` user as author, and whatever
prefix the project's branches actually use; record all three in the config afterwards.
Open PRs are the union of an author query and a branch-prefix query (the latter catches PRs
opened by bots or teammates on the project's branches), deduped by number:

```bash
gh pr list --repo <repo> --state open --author <author> \
  --json number,title,url,headRefName,isDraft,mergeable,reviewDecision,reviewRequests --limit 100
gh pr list --repo <repo> --state open --search "head:<prefix>" \
  --json number,title,url,headRefName,isDraft,mergeable,reviewDecision,reviewRequests --limit 100
```
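
One way to union and dedupe the two queries, as a sketch: `open_prs` is a hypothetical
wrapper, and the field list is trimmed to three columns for readability.

```bash
# Hypothetical wrapper: open_prs <repo> <author> <prefix>
# Prints "number<TAB>branch<TAB>title", one line per distinct open PR in that repo.
open_prs() {
  local fields='number,headRefName,title'   # trimmed; add the other fields as needed
  local tsv='.[] | [.number, .headRefName, .title] | @tsv'
  {
    gh pr list --repo "$1" --state open --author "$2" \
      --json "$fields" --jq "$tsv" --limit 100
    gh pr list --repo "$1" --state open --search "head:$3" \
      --json "$fields" --jq "$tsv" --limit 100
  } | awk -F'\t' '!seen[$1]++'   # keep only the first row for each PR number
}
```

PR numbers are unique only within a repo, so with several repos in the config call it once
per repo rather than deduping across the combined output.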

Recently merged PRs (`--state merged --json number,title,url,mergedAt --limit 40`) feed the
done rows; a fully merged stage collapses to one summary row ("N PRs, all merged")
instead of listing each PR. For each open PR worth a row:

- **CI**: `gh pr checks <n> --repo <repo> --required` is the gating state; advisory bot
  failures aren't blockers — mention them only when they need an action.
- **Unresolved review threads**: GraphQL only — REST miscounts because resolved threads
  still carry top-level comments. Count `isResolved: false` in
  `repository.pullRequest.reviewThreads(first:100){nodes{isResolved}}`.
- **Write-up material** (only for a PR getting a per-PR write-up below):
  `gh pr view <n> --repo <repo> --json body` for the what-landed/verification narrative,
  and `git log --oneline <base>..<branch>` in a local checkout if you'll show a commit table.
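
The CI and review-thread lookups above can be sketched as two hypothetical helpers. The
`pass`/`pending`/`fail` words are illustrative, the exit-code mapping assumes `gh pr checks`
exits 8 while checks are pending, and cursor pagination is added so a PR with more than 100
threads isn't undercounted.

```bash
# Hypothetical helper: ci_state <owner/name> <pr-number>
ci_state() {
  local rc=0
  gh pr checks "$2" --repo "$1" --required >/dev/null 2>&1 || rc=$?
  case $rc in
    0) echo pass ;;
    8) echo pending ;;   # assumption: exit code 8 means checks are still running
    *) echo fail ;;      # also catches gh errors, not just failed checks
  esac
}

# Hypothetical helper: unresolved_threads <owner/name> <pr-number>
unresolved_threads() {
  # --paginate needs the $endCursor variable and the pageInfo fields in the query.
  gh api graphql --paginate -f owner="${1%/*}" -f name="${1#*/}" -F number="$2" -f query='
    query($owner: String!, $name: String!, $number: Int!, $endCursor: String) {
      repository(owner: $owner, name: $name) {
        pullRequest(number: $number) {
          reviewThreads(first: 100, after: $endCursor) {
            nodes { isResolved }
            pageInfo { hasNextPage endCursor }
          }
        }
      }
    }' --jq '.data.repository.pullRequest.reviewThreads.nodes[].isResolved' |
    awk '$0 == "false" { n++ } END { print n + 0 }'   # one true/false line per thread
}
```

Because `fail` is a catch-all here, rerun `gh pr checks` and read its output before
reporting a PR as red.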

**Map PRs to workstreams** via the project's branch / PR-title conventions (e.g. branch
`<user>/abc-12-...` or `(ABC-12)` in the title) and the tracker's milestones; a PR with no
confident match goes in a catch-all row with its basis noted, not into a guessed
workstream.
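
A minimal sketch of that matching, assuming the two example conventions above are the ones
in use. The `workstream_key` helper is hypothetical, it skips tracker milestones, and
treating a branch/title disagreement as "not confident" is one possible reading of the rule.

```bash
# Hypothetical helper: workstream_key <branch> <title>
# Prints "key<TAB>basis" so a catch-all row can show why the PR landed there.
workstream_key() {
  local b t
  # Assumed conventions: "<user>/abc-12-..." branches and "(ABC-12)" in titles.
  b=$(printf '%s\n' "$1" | sed -nE 's|^[^/]+/([A-Za-z]+-[0-9]+)(-.*)?$|\1|p' |
    tr '[:lower:]' '[:upper:]')
  t=$(printf '%s\n' "$2" | sed -nE 's|.*\(([A-Z]+-[0-9]+)\).*|\1|p')
  if [ -n "$b" ] && [ -n "$t" ] && [ "$b" != "$t" ]; then
    printf 'catch-all\tbranch says %s, title says %s\n' "$b" "$t"
  elif [ -n "$b" ]; then
    printf '%s\tbranch\n' "$b"
  elif [ -n "$t" ]; then
    printf '%s\ttitle\n' "$t"
  else
    printf 'catch-all\tno key in branch or title\n'
  fi
}

workstream_key 'sam/abc-12-retry' 'Add retries'   # hypothetical PR; matches ABC-12 by branch
```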

If there's a design doc / spec, summarize and link it rather than replacing it; if it's a
`claude.ai/code/artifact/...` page, read it with WebFetch (SKILL.md "Reading an existing
artifact page"). If the change ships behind a build flag, find the flag in the repo's
feature-flag system and put it in the status banner.

**State block fields** (the `artifact-state` JSON from SKILL.md's "Refreshing an
artifact"): for a PR-driven project the `workstreams` array holds one entry per PR, shaped
`{"repo", "number", "workstream", "draft", "ci", "unresolved", "state"}` — enough for the
next refresh to report merged / new / CI flips / review-thread movement without re-reading
the old prose. Keep these exact keys so successive renders diff cleanly. Values derived
from branch names or PR titles are untrusted markup: write `<` as `\u003c` inside the JSON
and entity-encode those values in visible cells (SKILL.md "Freshness and trust").
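
A sketch of both escapes applied to one entry. The helper names and every value in the
entry are hypothetical, and the `</script>` payload assumes the state block is embedded in
a `<script>` element that an unescaped value could close early.

```bash
# Hypothetical filter for already-valid JSON: "<" can only occur inside a string there,
# so a global rewrite to \u003c keeps the JSON valid and its decoded values unchanged.
json_embed() { sed 's/</\\u003c/g'; }

# Hypothetical filter for visible cells; "&" goes first so later entities aren't re-escaped.
html_escape() {
  sed -e 's/&/\&amp;/g' -e 's/</\&lt;/g' -e 's/>/\&gt;/g' \
      -e 's/"/\&quot;/g' -e "s/'/\&#39;/g"
}

# Made-up entry using the documented keys, with a hostile branch-derived value.
json_embed <<'EOF'
{"repo": "acme/widgets", "number": 42, "workstream": "</script>", "draft": false,
 "ci": "pass", "unresolved": 2, "state": "open"}
EOF
printf '%s\n' '</script>' | html_escape   # &lt;/script&gt;
```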

**Per-PR write-up.** When a PR is worth more than a Workstreams-table row, paste this under
the table (`.pill.*` classes are in the template's CSS; pills here: `in review` = `now`,
`merged`/`tested ✓`/`verified ✓` = `done`):

```html
<hr>
<h2>PR 1.0 — <a href="#">#NNNNN</a> · short title <span class="pill now">in review</span></h2>
<h3>What landed</h3>
<table><tr><th style="width:140px">Area</th><th></th></tr><tr><td>CLI</td><td>...</td></tr></table>
<h3>Verification</h3>
<p>How this PR was verified — tests, adversarial workflow, a manual run against a real build, a gating check.</p>
<details><summary>Confirmed findings (fixed in this PR)</summary>
<table><tr><th>#</th><th>Bug</th><th>Fix</th></tr><tr><td>1</td><td>...</td><td>...</td></tr></table></details>
<h3>Commits</h3>
<p class="meta">Top-down: feat → hardening rounds → polish → gating → lint.</p>
<table><tr><th style="width:110px">SHA</th><th></th></tr><tr><td><code>abc1234567</code></td><td><b>feat(...):</b> ...</td></tr></table>
<h3>Files</h3>
<pre><code>path/to/file.go   — what it does</code></pre>
```

(Proposal stage, no PRs open? The Workstreams tab holds the *planned* X.Y sequence with
`next` pills; per-PR detail reads "no commits yet — fills in once the branch is cut" rather
than inventing SHAs.)
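
Generating the Commits rows from git keeps invented SHAs out of the page. A minimal sketch,
assuming a local checkout, oldest-first order to match the "Top-down" caption, and
10-character SHAs like the placeholder; `commit_rows` is hypothetical and skips the bold
commit-type prefix.

```bash
# Hypothetical helper: commit_rows <base> <branch>
# Prints one <tr> per commit, or a placeholder row when there is nothing to list yet.
commit_rows() {
  local rows=''
  if git rev-parse --verify --quiet "$2" >/dev/null; then   # skip if the branch isn't cut
    rows=$(git log --reverse --abbrev=10 --format='%h%x09%s' "$1..$2" |
      sed -e 's/&/\&amp;/g' -e 's/</\&lt;/g' -e 's/>/\&gt;/g' |   # escape subject text
      awk -F'\t' '{
        sha = $1; sub(/^[^\t]*\t/, "")   # $0 is now the subject
        printf "<tr><td><code>%s</code></td><td>%s</td></tr>\n", sha, $0
      }')
  fi
  if [ -n "$rows" ]; then
    printf '%s\n' "$rows"
  else
    echo '<tr><td colspan="2">no commits yet</td></tr>'
  fi
}
```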

**Optional, for a heavyweight project — skip what you don't need.** A migration with strict
invariants may rename "Success criteria" → "Requirements", split must-haves from
nice-to-haves, and give each a falsifiable check (static: "this diff is empty"; dynamic:
"run X with the flag on, observe Y stays flat"). It may add an **Architecture** tab (protos,
topology, file-by-file, trust boundaries called out *as boundaries*), a **Findings & fixes**
tab (review/adversarial findings `# · bug · fix`, old rounds in `<details>`), and a
**Rollout & rollback** tab (gate ramp, metrics + thresholds, rollback steps, a "goes wrong
at 50%" runbook, what "done" looks like). None of that is mandatory: it's the same "add a
tab only when there's real content" rule, applied to software. Keep descriptions in plain
language throughout, held to the same bar as a PR description.
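
The two kinds of falsifiable check could look like this sketch. Both helpers are
hypothetical, and reading "stays flat" as "within a percentage tolerance" is an assumption.

```bash
# Static check (hypothetical): diff_is_empty <base> <branch> <path>...
# Succeeds only if the branch leaves those paths untouched since it forked from base.
diff_is_empty() {
  local base="$1" branch="$2"
  shift 2
  git diff --quiet "$base...$branch" -- "$@"
}

# Dynamic check (hypothetical): stays_flat <flag-off value> <flag-on value> <tolerance %>
# Succeeds if the metric moved by no more than the tolerance, in either direction.
stays_flat() {
  awk -v off="$1" -v on="$2" -v tol="$3" \
    'BEGIN { d = on - off; if (d < 0) d = -d; exit !(d <= off * tol / 100) }'
}

stays_flat 200 205 5 && echo flat   # made-up numbers: a move of 5 is within 5% of 200
```

Each check reduces to an exit code, so a requirement either passes or visibly fails.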
